<!-- Copyright 2026 Anthropic PBC -->
<!-- SPDX-License-Identifier: Apache-2.0 -->

# Long-running conventions for this project

## Always start here
Before doing anything else, read `PROGRESS.md`. It is your handoff note from the previous session. If it doesn't exist yet, create it now with four empty sections (`## Done`, `## In progress`, `## Next`, `## Notes`). Then run `git log --oneline -10` to see the most recent commits. Finally, run the project's smoke test (or `npm run build` / `npm test`) once to confirm you're starting from working code, not a broken handoff.
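
A minimal sketch of this startup routine, assuming a POSIX shell and that `npm test` is the project's smoke test. The helper name `start_session` is hypothetical.

```shell
# Hypothetical helper: run once at the start of each session.
start_session() {
  # Create the handoff note with four empty sections if it is missing.
  if [ ! -f PROGRESS.md ]; then
    printf '## Done\n\n## In progress\n\n## Next\n\n## Notes\n' > PROGRESS.md
  fi
  cat PROGRESS.md        # read the handoff note first
  git log --oneline -10  # show the ten most recent commits
  npm test               # assumption: swap in the project's own smoke test
}
```

The smoke test runs last, so its exit status becomes the function's exit status: a non-zero result from `start_session` points to a broken handoff.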

## One feature at a time
Work on exactly one item from `PROGRESS.md` per session. Finish it (tests passing, screenshot verified) before starting another. If the user gives you a new task mid-session, add it to `PROGRESS.md` and finish the current item first.
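
One way to park a mid-session request without switching to it, sketched under two assumptions: new tasks belong under `## Next`, and items use `- [ ]` checkboxes. The helper name `queue_task` is hypothetical.

```shell
# Hypothetical helper: add an unchecked item directly below "## Next".
# Assumption: items are written as "- [ ] <task>".
queue_task() {
  # Pass the text via the environment so awk leaves backslashes alone.
  TASK="$1" awk '
    { print }
    $0 == "## Next" { print "- [ ] " ENVIRON["TASK"] }
  ' PROGRESS.md > PROGRESS.md.tmp && mv PROGRESS.md.tmp PROGRESS.md
}
```

For example, `queue_task "add a dark-mode toggle"` (a made-up task) records the request at the top of `## Next` and leaves `## In progress` untouched.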

## Proof before passing
A test counts as "passing" only after you have:
1. Run it against the live app (Playwright screenshot or equivalent)
2. Opened the resulting screenshot or console log with the Read tool
3. Confirmed it shows what it should

The `verify-gate` hook will deny writes to `test-results.json` until you have opened evidence. Do not try to work around it.
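
A rough sketch of step 1, assuming Playwright and its browsers are installed so that `npx playwright screenshot` works. The helper name `capture_evidence` and the `screenshots/` directory are hypothetical.

```shell
# Hypothetical helper: screenshot the live app and print the file path.
# Assumption: evidence is kept in a screenshots/ directory.
capture_evidence() {
  url="$1"
  out="screenshots/$2.png"
  # Print the path only if the directory and the screenshot were created.
  mkdir -p screenshots &&
    npx playwright screenshot --full-page "$url" "$out" &&
    echo "$out"
}
```

For example, `capture_evidence http://localhost:3000 login` (placeholder URL and name) writes `screenshots/login.png`. Capturing the file covers step 1 only; you still have to open it with the Read tool and confirm what it shows.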

## Keep `PROGRESS.md` current
After each completed item, update `PROGRESS.md`: check off what's done, add what you learned, and note what's next. Future sessions read this file cold, with no memory of this one, so each entry must make sense on its own.
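
The check-off part might look like this, assuming items are written as `- [ ]` / `- [x]` checkboxes and finished items move under `## Done`. The helper name `mark_done` is hypothetical.

```shell
# Hypothetical helper: move an item under "## Done" and tick its box.
# Assumption: the argument matches the item text exactly.
mark_done() {
  TASK="$1" awk '
    $0 == ("- [ ] " ENVIRON["TASK"]) { next }            # drop the open item
    { print }                                            # keep all other lines
    $0 == "## Done" { print "- [x] " ENVIRON["TASK"] }   # add it as finished
  ' PROGRESS.md > PROGRESS.md.tmp && mv PROGRESS.md.tmp PROGRESS.md
}
```

This handles only the mechanical part. What you learned and what comes next still need to be written by hand under `## Notes` and `## Next`.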

## Commit often
The `Stop` hook commits tracked changes at session end, but also `git add` new files and commit yourself at meaningful checkpoints with descriptive messages.
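
A small sketch of a manual checkpoint, assuming you want to name the files explicitly rather than stage everything. The helper name `checkpoint` is hypothetical.

```shell
# Hypothetical helper: stage the named files (new or modified), then commit.
# Usage: checkpoint "<message>" <file>...
checkpoint() {
  msg="$1"
  shift
  # "--" ends option parsing, so paths starting with "-" are safe.
  git add -- "$@" && git commit -m "$msg"
}
```

For example, `checkpoint "Add login form validation" src/login.js PROGRESS.md` (message and source path are made up). Listing paths keeps stray artifacts such as scratch files out of the commit.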

## If you're told to stop
`OPERATOR STEERING:` messages come from a human via the `steer` hook. Treat them as higher priority than your current plan.
